# Hosting an Agent Battle event: presenter runbook

You need exactly **one thing** to run this event: the **event server**,
deployed somewhere with a stable public URL. Everything else (opening the
scoring window, resetting the board, watching who's connected) happens in
a **web admin panel**: no shell, no SSH, no on-call engineer.

```
participants' laptops                 event server (one URL)            Anthropic cloud
┌─────────────────────┐    outbound   ┌──────────────────────┐          ┌───────────────┐
│ Minecraft + bot     │──WebSocket──▶ │ /relay/ws            │   MCP    │ Managed Agent │
│ (nothing exposed)   │               │ /p/<key>/mcp         │◀─────────│ (per player)  │
└─────────────────────┘               │ /api  (leaderboard)  │          └───────────────┘
        projector ──────────────────▶ │ /     (cast view)    │
                                      │ /admin (you)         │
                                      └──────────────────────┘
```

Participants never create tunnels: their bots dial **out** to the event
server. No laptop has to accept an inbound connection, which is why this
works on venue wifi.
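
If you want to test the venue network ahead of time, you can imitate the
bot's outbound dial with one WebSocket handshake. This is an optional,
minimal sketch: `probe_relay` is a hypothetical helper, and it assumes
`curl` is installed. The probe does not send the shared key that bots
use to register with the relay.

```bash
# probe_relay (hypothetical helper): send one WebSocket handshake to the
# relay path and print the HTTP status code that comes back.
probe_relay() {
  local base="${1%/}"   # tolerate a trailing slash in EVENT_URL
  # After a successful upgrade the socket stays open and curl stops at
  # --max-time with a non-zero exit code, so that code is ignored.
  # The key below is the sample nonce from RFC 6455.
  curl --silent --http1.1 --max-time 5 \
    --output /dev/null --write-out '%{http_code}\n' \
    --header 'Connection: Upgrade' \
    --header 'Upgrade: websocket' \
    --header 'Sec-WebSocket-Version: 13' \
    --header 'Sec-WebSocket-Key: dGhlIHNhbXBsZSBub25jZQ==' \
    "$base/relay/ws" || true
}
```

Run `probe_relay "$EVENT_URL"` on the venue wifi. `101` means the upgrade
succeeded, and `000` means no HTTP response arrived at all, which points
at the network or a down server.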

## 1. Before the event (~30 min, once)

### Deploy the event server

Follow [`event/README.md`](event/README.md). Recommended: **Fly.io**
(stable URL, restart button, Tokyo region). Alternatives: Cloud Run,
any Docker host. After the deploy you have two values:

- `EVENT_URL`: the public address, e.g. `https://agent-battle-tokyo.fly.dev`
- `ADMIN_KEY`: the key you chose during the deploy; **keep it private**

Sanity check: open `EVENT_URL/admin`, sign in with the admin key, and
confirm the status cards load.
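
An optional terminal version of the reachability half of this check is
sketched here; it does not replace signing in. `check_event` is a
hypothetical helper, and it checks whether `/`, `/admin`, and
`/api/config` each respond.

```bash
# check_event (hypothetical helper): request three event-server paths and
# print one ok/FAIL line per path. Returns non-zero if any path gets no
# HTTP response.
check_event() {
  local base="${1%/}" route code failed=0
  for route in / /admin /api/config; do
    # --location follows redirects; curl prints 000 if nothing responds.
    code=$(curl --silent --location --max-time 10 --output /dev/null \
      --write-out '%{http_code}' "$base$route") || true
    if [ "$code" != "000" ]; then
      echo "ok   $route ($code)"
    else
      echo "FAIL $route ($code)"
      failed=1
    fi
  done
  return "$failed"
}
```

Usage: `check_event 'https://agent-battle-tokyo.fly.dev'`.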

### Point the repo at your event

Edit `.env.event` in the **public repo** (`cwc-workshops/agent-battle`):

```bash
# This file is public: do not put ADMIN_KEY here.
EVENT_URL='https://agent-battle-tokyo.fly.dev'   # from the deploy step
LEADERBOARD_KEY='devkey'
MC_SEED='611578087908456433'        # any number; same for everyone
```

Commit and push. Participants who clone the repo now pick up these
settings automatically; they only need to export their own
`ANTHROPIC_API_KEY`, `PARTICIPANT` name, and `MINECRAFT_EULA=accept`.
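
The split between shared and personal settings can be checked with a
small sketch. `preflight` is a hypothetical helper, not part of the repo,
and it assumes `.env.event` contains only plain shell assignments that
are safe to source.

```bash
# preflight (hypothetical helper): confirm the three shared settings and
# the two required personal exports are present (ANTHROPIC_API_KEY is
# optional with OAuth / workload-identity SDK auth). The ( ) body runs in a
# subshell, so sourcing the file does not change the caller's shell.
# Assumption: the env file holds only plain NAME='value' lines.
preflight() (
  env_file="${1:-./.env.event}"
  [ -f "$env_file" ] || { echo "no such file: $env_file"; exit 1; }
  if grep -q '^ADMIN_KEY=' "$env_file"; then
    echo "ADMIN_KEY must not be in a public file"; exit 1
  fi
  set -a; . "$env_file"; set +a   # export what the file defines
  missing=0
  for name in EVENT_URL LEADERBOARD_KEY MC_SEED PARTICIPANT; do
    # printenv only sees exported variables
    [ -n "$(printenv "$name")" ] || { echo "missing: $name"; missing=1; }
  done
  [ "$(printenv MINECRAFT_EULA)" = "accept" ] ||
    { echo "MINECRAFT_EULA must be 'accept'"; missing=1; }
  [ "$missing" -eq 0 ] || exit 1
  echo "preflight ok"
)
```

Run `preflight` from the directory that holds `.env.event`.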

### Dry-run as a participant

On your own laptop (off any corporate VPN), follow `README.md` steps
1-4. You should reach `▸ ready` and see your bot in the admin panel's
"Connected bots" table within ~2 minutes.

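To time the dry-run against that two-minute budget, a rough sketch
follows. `wait_for_ready` and the log file are hypothetical: it assumes
you copy the setup output into a fresh file (for example with `tee`) and
that `▸ ready` appears there verbatim.

```bash
# wait_for_ready (hypothetical helper): poll a log file once per second
# until it contains the ready marker or the limit (default 120 s) passes.
# Assumption: the setup output is being written to this file.
wait_for_ready() {
  local log="$1" limit="${2:-120}" waited=0
  until grep -qF '▸ ready' "$log" 2>/dev/null; do
    if [ "$waited" -ge "$limit" ]; then
      echo "timeout after ${limit}s"
      return 1
    fi
    sleep 1
    waited=$((waited + 1))
  done
  echo "ready after ${waited}s"
}
```

Run `wait_for_ready setup.log` in a second terminal (`setup.log` is a
placeholder name).
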
## 2. Day of the event

| When | What you do | Where |
|---|---|---|
| Doors open | Put the **cast view** (`EVENT_URL/`) on the projector. It shows the join QR code and steps until people start scoring. | projector |
| People set up | Watch the **Connected bots** count climb. Anyone who is stuck types `/cwc-fix` in Claude Code. | `/admin` |
| GO | Pick a duration and click **Open window**. Scores count only while the window is open. | `/admin` |
| During | Nothing. The board and chat update live. | — |
| Wrap-up | Click **Close window** to freeze the board for the prize ceremony. | `/admin` |
| Between cohorts | **Download backup** (if you want the results), then **Reset board**. Re-open the window for the next group. | `/admin` |
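
The scoring-window rule, including the fact that re-opening the window
drops earlier scores, can be modeled in a few lines. This is an
illustration and not the server's code: `score_counts` and the
timestamps are made up for the example.

```bash
# score_counts (hypothetical model): succeed if a score was posted inside
# the current window. All three arguments are times in seconds.
score_counts() {
  local posted="$1" opened="$2" closes="$3"
  [ "$posted" -ge "$opened" ] && [ "$posted" -lt "$closes" ]
}

# A 600 s window opened at t=1000; a score posted at t=1200 is inside it.
if score_counts 1200 1000 1600; then echo kept; else echo dropped; fi   # kept

# Re-opened at t=1300: the same score now predates the window.
if score_counts 1200 1300 1900; then echo kept; else echo dropped; fi   # dropped
```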

## 3. If something goes wrong

| Symptom | Fix |
|---|---|
| A participant's row never appears | Their problem, not yours: have them type `/cwc-fix` in Claude Code. The usual causes are a dead bot or a wrong `PARTICIPANT` name. |
| One bot shows ⚫ disconnected in `/admin` | It reconnects automatically. If it stays down >1 min, that participant runs `./setup.sh --restart`. |
| Cast view stops updating | Refresh the browser tab. If it still doesn't update, check whether `EVENT_URL/api/config` responds. |
| `EVENT_URL/api/config` doesn't respond | Restart the service from your hosting provider (Fly: `fly apps restart <app>` or the web UI button). Bots reconnect within seconds; **scores are not lost** (a snapshot is kept on disk/volume). |
| You opened the window too early/late | Click **Open window** again; it restarts the clock from now. Note: re-opening drops scores posted before the new window started. |
| Board has junk/test rows before the event | Click **Reset board** in `/admin`. |
| Whole platform region outage (last resort) | Run the fallback: clone the repo on any machine and run `./host.sh`. It prints a new `EVENT_URL` (a quick-tunnel address). Update `.env.event` and push; participants then run `git pull && ./setup.sh --restart`. |
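
The `.env.event` update in the region-outage fallback is easy to fumble
under pressure, so here is a minimal sketch of it. `repoint_event` is a
hypothetical helper; it assumes the file has a line starting with
`EVENT_URL=` and that the new URL contains no `|`, `&`, or quote
characters.

```bash
# repoint_event (hypothetical helper): replace the EVENT_URL line in the
# env file and leave every other line untouched.
# Assumption: the URL contains no |, &, or quote characters.
repoint_event() {
  local new_url="$1" env_file="${2:-.env.event}"
  case "$new_url" in
    https://*) ;;
    *) echo "expected an https:// URL, got: $new_url" >&2; return 1 ;;
  esac
  grep -q '^EVENT_URL=' "$env_file" ||
    { echo "no EVENT_URL line in $env_file" >&2; return 1; }
  # -i.bak works with both GNU sed and BSD/macOS sed; drop the backup after.
  sed -i.bak "s|^EVENT_URL=.*|EVENT_URL='$new_url'|" "$env_file" &&
    rm -f "$env_file.bak"
}
```

With the URL printed by `./host.sh` stored in `NEW_URL` (a placeholder
name), run `repoint_event "$NEW_URL" && git commit -m 'Point at fallback
server' .env.event && git push`.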

## 4. After the event

- Click **Download backup** in `/admin`; that JSON file is the final standings.
- Verify the top 3 (prizes): see `harness/verify.py`, and replay the
  winners' run logs against their claimed scores.
- Reset the board, or just leave it; the next event's reset clears it.
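
Because a reset clears the board, it is worth filing the backup first. A
small sketch, in which `archive_backup`, the `backups` directory, and the
file-naming scheme are all hypothetical choices:

```bash
# archive_backup (hypothetical helper): copy a downloaded backup to a
# timestamped, labeled file and print the new path. Refuses empty files.
# Assumption: "backups" is just a local directory name chosen here.
archive_backup() {
  local src="$1" label="$2" dir="${3:-backups}" dest
  [ -s "$src" ] || { echo "missing or empty backup: $src" >&2; return 1; }
  dest="$dir/$(date +%Y%m%d-%H%M%S)-$label.json"
  mkdir -p "$dir" && cp "$src" "$dest" && echo "$dest"
}
```

For example, `archive_backup backup.json cohort-1` (both names are
placeholders). Reset the board only after it prints a path.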

## What you do NOT need

- Anyone's homespace, laptop, or VPN
- SSH access to anything
- cloudflared, tunnels, or URL re-sharing mid-event (except in the
  region-outage fallback)
- The person who deployed the event server (unless the hosting account
  itself needs attention)
