# Agent Battle — Claude plays Minecraft

> **Workshop demo.** Not maintained and not accepting
> contributions. Report security issues to
> security@anthropic.com; we do not commit to fixes or
> timelines.
>
> Not an official Minecraft event. Anthropic is not affiliated
> with, endorsed by, or sponsored by Microsoft / Mojang. The
> Minecraft trademarks, characters, and game are the property
> of Microsoft / Mojang.

A 45-minute hands-on workshop on **Claude Managed Agents**.
You configure an agent (model + system prompt + skills + MCP tools);
Anthropic's cloud runs it, and the agent drives your local Minecraft
bot over MCP (Model Context Protocol). Most diamonds wins; fewest
tokens breaks ties. Only your best single run counts.

Your bot connects **outbound** to the event server, and the cloud
agent reaches it through that connection, so nothing on your machine
is exposed to the internet and no tunnels are created.

> Hosting a session? See [`HOST.md`](HOST.md). Everyone else,
> read on.

## 1. Clone

```bash
git clone https://github.com/anthropics/cwc-workshops
cd cwc-workshops/agent-battle
```

## 2. Set your env (in the same terminal)

```bash
export ANTHROPIC_API_KEY="sk-ant-..."     # console.anthropic.com → API Keys
                                          # (optional if your environment has
                                          #  OAuth / workload-identity SDK auth)
export PARTICIPANT="<your-unique-name>"
export MINECRAFT_EULA=accept              # you have read https://www.minecraft.net/eula and agree
```

The event server URL and world seed come from `.env.event` in
this directory, which `setup.sh` reads automatically. If the host
announces a new URL mid-session, run `git pull` to pick it up (or
`export EVENT_URL=...` to override it).

Export these variables **before** launching Claude Code: a process
inherits only the environment that existed when it started.
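
To sanity-check this step before launching anything, here is a
minimal sketch. `check_env` and `event_url` are hypothetical
helpers, not part of this repo, and `event_url` reads the
single-quoted `EVENT_URL='...'` line in `.env.event`.

```bash
# Hypothetical helper: fail if a required variable is not exported.
# printenv is a child process, so it only sees exported variables.
check_env() {
  local name missing=0
  for name in PARTICIPANT MINECRAFT_EULA; do
    if [ -z "$(printenv "$name")" ]; then
      echo "not exported: $name" >&2
      missing=1
    fi
  done
  # The API key is optional with OAuth / workload-identity auth: warn only.
  if [ -z "$(printenv ANTHROPIC_API_KEY)" ]; then
    echo "note: ANTHROPIC_API_KEY is not exported" >&2
  fi
  return "$missing"
}

# Hypothetical helper: an exported EVENT_URL wins over the file.
# The file contains a single-quoted line EVENT_URL='<url>'.
event_url() {
  if [ -n "$(printenv EVENT_URL)" ]; then
    printenv EVENT_URL
  else
    sed -n "s/^EVENT_URL='\([^']*\)'.*/\1/p" "${1:-.env.event}" | tail -n 1
  fi
}
```

Usage: `check_env && event_url`. A variable set without `export`
is reported as missing, because Claude Code would not see it either.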

## 3. Setup

```bash
claude --permission-mode acceptEdits
```

At the Claude Code prompt, type:

```
/cwc-setup
```

Claude installs dependencies, starts your local Minecraft server and
bot, connects the bot to the event relay, and fixes whatever breaks
on your machine (Java, npm, ports, PEP 668, stale processes). It
ends with `▸ ready` and takes ~90s on a cold first run, ~25s after.

> The `--permission-mode acceptEdits` flag lets `/cwc-setup` run
> its shell steps without a y/n prompt for each. If Claude Code
> itself errors (e.g. *"previous_message_id must be from a prior
> response"*), that's a transient CC hiccup — Ctrl-C and relaunch.
> If your CC normally uses subscription auth and the workshop
> `ANTHROPIC_API_KEY` confuses it, launch CC first (it'll use its
> stored auth), then export the key after for `my_agent.py`.
>
> No Claude Code? Run `./setup.sh` instead — same script, you
> just troubleshoot it yourself.
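
If the key is already exported, one way to get the same effect is
to hide it from Claude Code only. This is a small sketch using
`env -u`; `without_key` is a hypothetical name, and it assumes
Claude Code falls back to its stored auth when the key is absent,
as described in the note above.

```bash
# Hypothetical helper: run a command with ANTHROPIC_API_KEY removed
# from its environment. The current shell keeps the variable.
without_key() {
  env -u ANTHROPIC_API_KEY "$@"
}
```

Usage: `without_key claude --permission-mode acceptEdits`. After
Claude Code exits, `python3 my_agent.py` in the same terminal still
sees the key.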

## 4. Run

```bash
python3 my_agent.py
```

> If setup said it created `.venv/` (Homebrew/Debian Python), run
> `source .venv/bin/activate` first in any new terminal; otherwise
> `python3` won't see the installed dependencies.
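
If you'd rather not activate the venv each time, calling its
interpreter directly also picks up its packages. A minimal sketch,
assuming the standard `.venv/bin/python3` layout; `agent_python` is
a hypothetical helper.

```bash
# Hypothetical helper: print the venv interpreter if setup created
# one, otherwise fall back to the system python3.
# Assumption: run from the agent-battle directory.
agent_python() {
  if [ -x .venv/bin/python3 ]; then
    echo .venv/bin/python3
  else
    echo python3
  fi
}
```

Usage: `"$(agent_python)" my_agent.py`.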

**Every run is 5 minutes and posts to the leaderboard.** Open
`http://localhost:8088/view` to watch your bot's first-person camera
with a live 💎 counter and inventory. (Fallback: `localhost:3007`.)
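
To see which of the two viewers is up, you could probe them in
order. This sketch assumes `curl` is installed and that both URLs
answer a plain GET with a success status when healthy;
`viewer_url` is a hypothetical helper.

```bash
# Hypothetical helper: print the first viewer URL that responds.
viewer_url() {
  local url
  for url in http://localhost:8088/view http://localhost:3007/; do
    # -f treats HTTP errors (such as a 404) as failure.
    if curl -fs -o /dev/null --max-time 2 "$url"; then
      echo "$url"
      return 0
    fi
  done
  echo "no viewer is responding" >&2
  return 1
}
```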

Run as many times as you want: **only your best 5-minute run
counts**, and runs don't sum. The 5-minute cap and the start position
are fixed by the bot and enforced by the leaderboard, not by
anything in `my_agent.py`.
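
The ranking rule (most diamonds, then fewest tokens) can be sketched
as a two-key sort. The `best_run` helper, the
`name diamonds tokens` line format, and the numbers are all made up
for illustration; this is not the leaderboard's code.

```bash
# Hypothetical helper: read "name diamonds tokens" lines on stdin
# and print the best one (diamonds descending, then tokens ascending).
best_run() {
  sort -k2,2nr -k3,3n | head -n 1
}

# Made-up runs: run2 and run3 tie on diamonds, run3 used fewer tokens.
printf '%s\n' "run1 4 90000" "run2 6 120000" "run3 6 80000" | best_run
# prints: run3 6 80000
```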

## 5. Iterate

Open `my_agent.py`, find the `AGENT = dict(...)` block, and write
your `system` prompt. Re-run step 4. Repeat.

For feedback faster than 5 minutes:

```bash
python3 my_agent.py --eval
```

This takes ~30-60s. It scores your config on a set of single-turn
decision probes and tells you which ones it gets wrong, with no
Minecraft run and no luck from where diamond veins happen to be.
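
To see what a prompt edit changed, one option is to keep the
previous eval output and diff against it. A rough sketch;
`eval_diff` and the two file names are hypothetical.

```bash
# Hypothetical helper: run the eval, save its output, and show the
# diff against the previous run (file names are arbitrary).
eval_diff() {
  if [ -f eval.last.txt ]; then
    mv eval.last.txt eval.prev.txt
  fi
  python3 my_agent.py --eval 2>&1 | tee eval.last.txt
  if [ -f eval.prev.txt ]; then
    echo "== changes since previous eval =="
    # diff exits 1 when the files differ; that is not an error here.
    diff eval.prev.txt eval.last.txt || true
  fi
}
```

Model output may vary between identical runs, so treat a single
flipped probe as a hint rather than proof.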

## 6. If anything breaks

In Claude Code, run **`/cwc-fix`**. Or use the blunt instrument,
which restarts everything and deletes the agent cache:

```bash
./setup.sh --restart && rm -f .agent_cache.json
```

---

## What to expect

The bot starts at y=-40 with an iron pickaxe and spare materials.
Even with an empty `system`, Claude gets diamonds — it knows
Minecraft. The competition is **efficiency**: more diamonds per
token in a 5-minute run. The default agent chats too much, polls
state redundantly, and doesn't relocate after veins; a tuned
`system` fixes those.

Worth discovering yourself: attaching the wiki MCP *without* a
prompt nudge gives the agent a `lookup()` tool it never calls; a
from-scratch prompt that ignores the `start_kit` inventory can send
the agent crafting things it already has. Both are real lessons
about agent composition.

## Known issues

**Viewer is blank blue underground** → prismarine-viewer issue
#250 (it doesn't render y<0). `npm install` runs a postinstall patch;
if you have an old `node_modules`, run
`(cd bot && node patch-viewer.cjs) && ./setup.sh --restart`, then
hard-refresh (Cmd-Shift-R on macOS, Ctrl-Shift-R elsewhere). The HUD
overlay works regardless.

**"Cannot GET /view"** → a stale bot from an earlier clone is
holding port 8088. Run `./setup.sh --restart` (or `/cwc-fix`).
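
To confirm which process holds the port before restarting, a quick
sketch, assuming `lsof` is installed; `port_owner` is a hypothetical
helper and it only reports, it doesn't kill anything.

```bash
# Hypothetical helper: print PID and command line of every process
# listening on the given TCP port (prints nothing if lsof finds none).
port_owner() {
  local pid
  # -t prints bare PIDs; -sTCP:LISTEN keeps only listening sockets.
  for pid in $(lsof -nP -t -iTCP:"$1" -sTCP:LISTEN); do
    ps -o pid= -o args= -p "$pid"
  done
}
```

Usage: `port_owner 8088`.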

**"bot is not connected to the relay"** → your bot lost its
connection to the event server; it reconnects automatically within
seconds. If the error persists, run `./setup.sh --restart`.

## Layout

```
my_agent.py        the AGENT = dict(...) block — your whole interface
setup.sh           participant launcher (deps, server, bot, relay)
host.sh            facilitator: self-hosted event server (fallback path)
HOST.md            facilitator runbook
CLAUDE.md          troubleshooting playbook (Claude Code reads this)
.claude/commands/  /cwc-setup, /cwc-fix
skills/            opt-in mining skill (a lever)
bot/               mineflayer bot, MC server, relay client
harness/           logging, --eval probes, verify.py, Messages-API reference
event/             the shared event server (leaderboard + wiki MCP + bot
                   relay + admin panel) — facilitators deploy this; you
                   don't run it (setup.sh starts a local one in solo mode)
```

## License

Apache 2.0 — see [`LICENSE`](../LICENSE).
